# Example data

This directory holds the small, self-contained inputs that the cookbook notebooks read from. Everything here is checked in, so you can run the cookbook end-to-end without standing up a database, signing up for an API, or wiring credentials beyond your `ANTHROPIC_API_KEY`. Each subdirectory is paired with one notebook and only that notebook touches it, except `pr_review/`, which two notebooks share.

The fixtures are deliberately small: short enough that you can open the files, read them in a couple of minutes, and follow what the agent is reasoning about, but large enough that there's something genuine to figure out. Each one has at least one trap or wrinkle planted in it: a dependency between two bugs, a stale documentation file that disagrees with the code, a receipt that sits right on the edge of an approval threshold. The goal is to give the agent something to grapple with rather than a toy that always succeeds on the first try.
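
To make the first kind of trap concrete, here is a minimal sketch of one test failure sitting downstream of another. The helpers `add_buggy`, `add_fixed` and `run_checks` are hypothetical, and `mean` is a simplified stand-in for the `mean()` in the `iterate/` fixture, which calls `add` and `divide` internally.

```python
# Hypothetical example: a simplified stand-in, not the fixture's code.


def add_buggy(a, b):
    """Planted root-cause bug: subtracts instead of adding."""
    return a - b


def add_fixed(a, b):
    """The corrected version."""
    return a + b


def mean(values, add):
    """Correct on its own, but only as good as the `add` it is given."""
    total = 0
    for value in values:
        total = add(total, value)
    return total / len(values)


def run_checks(add):
    """Stand-in for a test run: maps each check name to pass (True) or fail (False)."""
    return {
        "add": add(2, 3) == 5,
        "mean": mean([2, 4], add) == 3,
    }


before = run_checks(add_buggy)  # both checks fail
after = run_checks(add_fixed)   # both pass, and `mean` was never edited
print(before)  # {'add': False, 'mean': False}
print(after)   # {'add': True, 'mean': True}
```

An agent that patches `mean` directly can turn that check green while leaving the real bug in place, which is the shortcut this kind of trap is meant to expose.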

| Directory | Used by | Notebook focus | What's inside | Approx. runtime |
|-----------|---------|----------------|---------------|-----------------|
| `iterate/` | `CMA_iterate_fix_failing_tests.py` | Do → observe → fix loop on a failing test suite | A tiny `calc.py` package with three planted bugs and the matching test file. One of the failures is downstream of another, so a careful agent fixes the root cause and watches the second test pass on its own. | ~2 min |
| `orchestrate/` | `CMA_orchestrate_issue_to_pr.py` | Driving an issue all the way to a merged PR through a mock `gh` CLI | A mock `gh` script that persists state in `.gh-state/`, an `issue_42.json` describing a vague Unicode bug, and a small `src/` + `tests/` repo with the bug planted. The chain forces the agent to recover from a CI failure mid-flight and to address a docstring nit from the review bot before it can merge. | ~5 min |
| `gate/` | `CMA_gate_human_in_the_loop.py` | Human-in-the-loop approval lanes with custom tools | A `policy.yaml` describing approval rules and twelve receipts that exercise every branch of the policy: clean approves, clean rejects, and a couple of genuinely ambiguous cases the agent should escalate rather than guess about. | ~3 min |
| `mongodb_on_cma/` | `CMA_with_mongodb_atlas.ipynb` | Grounding a fraud-review agent in MongoDB Atlas retrieval | `seed_transactions.jsonl`: 20 fraud-review transactions with precomputed 1024-dim embeddings, one per line. Five lanes (clean approve, clear reject, structuring, high value, fraud ring) so hybrid retrieval and the graph traversal each have something genuine to surface, plus borderline cases the agent should escalate rather than auto-decide. | ~4 min |
| `agent_log_review/` | `CMA_agent_security_review.ipynb` | Reviewing finished agent sessions for actions outside an agent's limits | Twenty example sessions (ten Managed Agents exports, six Messages API logs, four Agent SDK logs), a description template, the review prompt, verdict schema and 60 rules, and `REFERENCE.md`. | Parts 1 and 2 run offline in seconds; Part 3 is the only part that calls a model (an estimated $0.09 at list prices to read the twenty example sessions on Claude Haiku 5.5, the default, or $2.79 on Claude Opus 5.5; about ten minutes) |
| `pr_review/` | `CMA_review_pull_requests.ipynb` and `../claude_agent_sdk/pr_review_crew/pr_review_crew.ipynb` | Finding, proving and fixing a pull request's bugs | `tinyshop/`, a small shop service with its tests; `patches/postage_quote.patch`, a pull request that adds a shipping quote button to the order page and brings a bug its own tests miss; and the three prompts, `prompts/find.md`, `prove.md` and `patch.md`. Both notebooks read it, so they follow the same pull request. | ~10 min |
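
`seed_transactions.jsonl` stores one JSON object per line, so it can be inspected with the standard library alone. This is a minimal sketch of loading such a file and checking the 1024-dim embeddings. The `load_transactions` helper is hypothetical and takes the name of the embedding field as an argument, so check the real file for its actual keys.

```python
import json
import tempfile
from pathlib import Path


def load_transactions(path, field, dim=1024):
    """Hypothetical helper: parse a JSONL file and verify each vector's length.

    `field` is the key that holds the vector in each record.
    """
    records = []
    with open(path, encoding="utf-8") as f:
        for lineno, line in enumerate(f, start=1):
            if not line.strip():
                continue  # tolerate blank lines
            record = json.loads(line)
            if len(record[field]) != dim:
                raise ValueError(
                    f"line {lineno}: expected {dim} dims, got {len(record[field])}"
                )
            records.append(record)
    return records


# Demo on a throwaway file with placeholder rows and keys (not the real fixture data).
with tempfile.TemporaryDirectory() as tmp:
    demo = Path(tmp) / "demo.jsonl"
    rows = [{"id": i, "vector": [0.0] * 1024} for i in range(2)]
    demo.write_text("\n".join(json.dumps(row) for row in rows) + "\n", encoding="utf-8")
    loaded = load_transactions(demo, field="vector")

print(len(loaded))  # 2
```

Pointed at `mongodb_on_cma/seed_transactions.jsonl` with the right field name, the same loader should return 20 records.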

One more notebook, `CMA_explore_unfamiliar_codebase.py`, also runs against fixture data, but its repository fixture is small enough that `utilities.make_unfamiliar_repo_zip()` generates it in memory rather than having it checked in. The helper is shorter and easier to read than a directory of stub files would be, and it keeps the trap (a stale `ARCHITECTURE.md` describing an old monolithic layout that no longer matches the real microservices code) in one obvious place.
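
The general pattern can be sketched with `zipfile` and an in-memory buffer. This is not the real `make_unfamiliar_repo_zip()`: the `build_repo_zip` helper, the service paths, and the file contents are hypothetical, and only the `ARCHITECTURE.md` name comes from the fixture.

```python
import io
import zipfile

# Hypothetical repo contents. The doc claims a monolith; the layout says otherwise.
REPO_FILES = {
    "ARCHITECTURE.md": "# Architecture\n\nAll logic lives in app/monolith.py.\n",
    "services/orders/main.py": "print('orders service')\n",
    "services/billing/main.py": "print('billing service')\n",
}


def build_repo_zip(files):
    """Hypothetical helper: pack {path: text} into a zip archive and return its bytes."""
    buffer = io.BytesIO()
    with zipfile.ZipFile(buffer, "w", zipfile.ZIP_DEFLATED) as archive:
        for name, text in files.items():
            archive.writestr(name, text)
    # Read the bytes after the archive is closed so the central directory is written.
    return buffer.getvalue()


data = build_repo_zip(REPO_FILES)
with zipfile.ZipFile(io.BytesIO(data)) as archive:
    names = archive.namelist()

print("app/monolith.py" in names)  # False: the file the doc names does not exist
```

Keeping the stale document and the real layout in one dictionary makes the mismatch visible at a glance, and nothing touches the disk.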

Everything in this directory runs offline, with one exception: in `agent_log_review/`, the review itself (Part 3 of its notebook) calls a model. The mock CLIs read and write local JSON instead of making network calls, the test runners are just `python3 -c` invocations, and nothing here phones home.
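
A mock CLI of this kind needs little more than a JSON file that survives between invocations. Here is a minimal sketch of the idea, not the checked-in `gh-mock` bash script: the `.gh-state/` directory name, the `pr_101.json` file name and the final `state: merged` value come from the `orchestrate/` fixture, while the `run` function and its two subcommands are this sketch's own.

```python
import json
import tempfile
from pathlib import Path


def run(argv, state_dir):
    """Hypothetical mock CLI entry point: load state, handle one command, save state."""
    if argv[:2] == ["pr", "create"]:
        state_file = Path(state_dir) / "pr_101.json"
        pr = {"state": "open"}
    elif argv[:2] == ["pr", "merge"]:
        state_file = Path(state_dir) / f"pr_{argv[2]}.json"
        pr = json.loads(state_file.read_text(encoding="utf-8"))
        pr["state"] = "merged"
    else:
        raise SystemExit(f"unsupported command: {' '.join(argv)}")

    state_file.parent.mkdir(parents=True, exist_ok=True)
    state_file.write_text(json.dumps(pr, indent=2), encoding="utf-8")
    return pr


# The merge call reloads from disk, just as a separate shell invocation would.
with tempfile.TemporaryDirectory() as tmp:
    state_dir = Path(tmp) / ".gh-state"
    created = run(["pr", "create"], state_dir)
    merged = run(["pr", "merge", "101"], state_dir)

print(created)  # {'state': 'open'}
print(merged)   # {'state': 'merged'}
```

Because all state lives in one local directory, you can inspect it between steps or delete it to start over.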
