# Gate, expense approver

This example consists of a `policy.yaml` and twelve receipts (`inbox/receipts.jsonl`), both used by `CMA_gate_human_in_the_loop.py`. The agent classifies each receipt against the policy with two custom tools: `decide()` for clear approvals and rejections, and `escalate()` for anything ambiguous.

The twelve receipts are designed to exercise every branch of the policy: a handful that should auto-approve cleanly, one missing a receipt image where the policy requires one, a couple in the manager-approval band, two over the threshold, one travel charge that escalates regardless of amount, and one with a deliberately ambiguous category. A healthy run produces a mix of `approve`, `reject`, and `escalated` decisions, never the same decision for every receipt.
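
The healthy-run criterion can be sketched as a quick check. This assumes the run's outcomes are available as a list of decision strings, one per receipt, and reads "a mix" as all three decision values appearing at least once. The helper `is_healthy_run` and the sample lists are hypothetical.

```python
from collections import Counter

DECISION_VALUES = {"approve", "reject", "escalated"}
EXPECTED_RECEIPTS = 12


# Hypothetical helper: assumes one decision string per receipt.
def is_healthy_run(outcomes: list[str]) -> bool:
    """True if there are twelve outcomes covering exactly the three values."""
    counts = Counter(outcomes)
    return len(outcomes) == EXPECTED_RECEIPTS and set(counts) == DECISION_VALUES


# Illustrative splits only, not the expected result for the real receipts.
mixed = ["approve"] * 4 + ["reject"] * 4 + ["escalated"] * 4
print(is_healthy_run(mixed))               # True
print(is_healthy_run(["escalated"] * 12))  # False
```

The check catches degenerate runs, such as an agent that escalates everything, but it does not verify that each individual receipt got the right decision.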
