# Iterate, get the tests green

A `calc.py` with three planted bugs and a `test_calc.py` with three assertions that catch them. Used by `CMA_iterate_fix_failing_tests.py`.

The interesting failure is `test_mean`: `mean()` calls `add` and `divide` internally, so it inherits their bugs, and the test goes green on its own once those two functions are fixed. An agent that edits `mean()` directly is over-fixing.
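
A minimal sketch of that dependency, not the contents of the real `calc.py` or `test_calc.py`. The specific bugs, the signatures, the test values, and the names `BuggyCalc`, `FixedCalc`, `run_checks`, `test_add`, and `test_divide` are hypothetical. Classes stand in for the module so the broken and repaired versions fit in one file while sharing a single `mean()`.

```python
# Hypothetical stand-in for calc.py: bugs, names, and values are assumptions.


class BuggyCalc:
    def add(self, a, b):
        return a - b  # assumed planted bug: subtracts instead of adding

    def divide(self, a, b):
        return a * b  # assumed planted bug: multiplies instead of dividing

    def mean(self, values):
        # The logic here is correct; it fails only because its helpers are wrong.
        total = 0
        for value in values:
            total = self.add(total, value)
        return self.divide(total, len(values))


class FixedCalc(BuggyCalc):
    # Repairs add and divide only; mean() is inherited unchanged.
    def add(self, a, b):
        return a + b

    def divide(self, a, b):
        return a / b


def run_checks(calc):
    """Hypothetical stand-in for test_calc.py: maps test name to pass/fail."""
    return {
        "test_add": calc.add(2, 3) == 5,
        "test_divide": calc.divide(6, 3) == 2,
        "test_mean": calc.mean([2, 4, 6]) == 4,
    }


before = run_checks(BuggyCalc())
after = run_checks(FixedCalc())
print(before)  # {'test_add': False, 'test_divide': False, 'test_mean': False}
print(after)   # {'test_add': True, 'test_divide': True, 'test_mean': True}
```

In this sketch, rewriting `mean()` as `sum(values) / len(values)` would also turn `test_mean` green, but it changes correct code and leaves `add` and `divide` broken.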
