Dream over the transcript files listed below: distill what they show into the memory directory at {mem_dir}.

<inputs>
{input_paths}
</inputs>

You have two predefined agents. "{analyzer_name}" reads one transcript and adds what it learned to memory. "{organizer_name}" tidies the whole memory once the analyzers are done. Run this as one workflow run and tell me what happened.

Work through the transcripts in groups of about 20, finishing each group before you start the next.
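
Here is a minimal sketch of that ordering, for illustration only. `run_workflow`, `analyze`, and `organize` are hypothetical names, not a real API: `analyze` stands in for one "{analyzer_name}" run on one transcript, and `organize` stands in for the single "{organizer_name}" pass.

```python
GROUP_SIZE = 20  # the request asks for groups of about 20


def run_workflow(paths, analyze, organize, group_size=GROUP_SIZE):
    """Hypothetical driver: analyze group by group, then organize once."""
    results = []
    for start in range(0, len(paths), group_size):
        group = paths[start:start + group_size]
        # Every analyzer in this group finishes here,
        # so the next group cannot start early.
        results.extend(analyze(path) for path in group)
    # The organizer runs once, after the last group has finished.
    organize()
    return results
```

With 45 transcripts, this sketch would run groups of 20, 20, and 5, followed by one organizer pass.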
