# Notes from the tidewick maintainers' channel (pasted by hand)

Not a transcript: a developer copied these out of a team chat so the memory would have them.

- 2026-01-14: Agreed that Python 3.11 stays the minimum version until at least the end of 2026. Pattern
  matching is fine to use; features introduced in 3.12 are not allowed yet.
- 2026-01-14: No third-party dependencies, ever, including in tests. Someone asked about pytest; the answer
  was no, unittest only (this is decision record 0001).
- 2026-02-02: Station ids are lowercase kebab-case and double as file names. A request to allow underscores
  was declined.
- 2026-02-11: The 0.x text data format is retired. legacy_parser.py stays only until the two remaining 0.x
  files held by a downstream user are converted; then it gets deleted. Nobody should add new callers of it.
- 2026-02-20: Times in station files are local standard time year-round. We will not add daylight-saving
  handling to the library; a printed table that shows daylight time will differ from our times by an hour in
  summer, and that is expected. If this keeps confusing people, the fix is a sentence in the README, not code.
- 2026-03-03: Releases are cut by hand: changelog entry, bump `__version__`, tag vX.Y.Z. There is no CI
  publish step yet; "set up publishing" is an open item with no owner.
- Open question (no decision): whether predictions should carry the station's datum in their output. Leaning
  yes.
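
The 2026-02-02 station id rule could be checked with something like this minimal sketch. It is not tidewick's
code: the name `is_valid_station_id` is hypothetical, and allowing digits is an assumption, since the note only
says lowercase kebab-case with no underscores.

```python
import re

# Assumption: digits are allowed alongside lowercase ASCII letters.
# One or more alphanumeric groups joined by single hyphens.
_STATION_ID = re.compile(r"[a-z0-9]+(?:-[a-z0-9]+)*")


def is_valid_station_id(station_id: str) -> bool:
    """Hypothetical helper: True if the whole string is lowercase kebab-case."""
    return _STATION_ID.fullmatch(station_id) is not None


# Made-up ids, for illustration only.
print(is_valid_station_id("north-harbor"))  # True
print(is_valid_station_id("north_harbor"))  # False: underscores were declined
```

Because ids double as file names, a pattern this strict also rejects path separators, dots, and spaces.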
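
The one-hour summer difference from the 2026-02-20 note can be illustrated with a small sketch. It only shows
the arithmetic and is not meant for the library, which will not get daylight-saving handling. The offsets
(UTC-5 standard, UTC-4 daylight), the sample time, and the name `as_printed_in_summer` are assumptions.

```python
from datetime import datetime, timedelta, timezone

# Assumed offsets for a hypothetical station; real stations will differ.
STANDARD = timezone(timedelta(hours=-5))
DAYLIGHT = timezone(timedelta(hours=-4))


def as_printed_in_summer(station_time: datetime) -> datetime:
    """Hypothetical helper: show a naive station-file time on the daylight clock."""
    # Station files are standard time year-round, so attach that offset, then convert.
    return station_time.replace(tzinfo=STANDARD).astimezone(DAYLIGHT)


file_time = datetime(2026, 7, 1, 6, 30)  # made-up station-file entry
print(as_printed_in_summer(file_time).strftime("%H:%M"))  # 07:30
```

Both readings name the same instant; only the clock label differs.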
