# Orchestrate: drive an issue to a merged PR

Self-contained mock of a maintainer workflow, used by `CMA_orchestrate_issue_to_pr.py`. The cookbook zips this directory and hands it to the agent.

- `gh-mock`: bash script that fakes the relevant `gh` subcommands. State persists in `.gh-state/`.
- `issue_42.json`: Unicode bug report (`Café Culture` → `caf-culture`). It is vague enough that the agent has to read the code.
- `src/url_utils.py` + `src/blog.py` + `tests/test_urls.py`: the buggy `slugify()` and the failing tests that catch it.
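
To see how `Café Culture` can turn into `caf-culture`, here is a minimal sketch that uses an ASCII-only character filter. `naive_slugify` and `folded_slugify` are hypothetical names, not the code in `src/url_utils.py`, and NFKD folding is one possible approach rather than the fix the tests require.

```python
import re
import unicodedata


def naive_slugify(text: str) -> str:
    """Hypothetical buggy version with an ASCII-only filter."""
    # "é" is outside [a-z0-9], so it is treated as a separator and lost.
    return re.sub(r"[^a-z0-9]+", "-", text.lower()).strip("-")


def folded_slugify(text: str) -> str:
    """Hypothetical fix: fold accented letters to ASCII before filtering."""
    # NFKD splits "é" into "e" plus a combining accent.
    decomposed = unicodedata.normalize("NFKD", text)
    # Dropping non-ASCII code points removes the accent and keeps the "e".
    ascii_text = decomposed.encode("ascii", "ignore").decode("ascii")
    return re.sub(r"[^a-z0-9]+", "-", ascii_text.lower()).strip("-")


print(naive_slugify("Café Culture"))   # caf-culture
print(folded_slugify("Café Culture"))  # cafe-culture
```

NFKD only helps with characters that have a decomposition: letters such as `ß` and `ø` have none, so this sketch drops them. `tests/test_urls.py` is the authority on what a complete fix must handle.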

Two recovery points are planted: an incomplete first fix fails CI with a pytest traceback, and the mock reviewer-bot blocks the merge if `slugify()` is missing a docstring. A healthy run ends with `.gh-state/pr_101.json` showing `state: merged`, `ci/test: pass`, and an `APPROVED` review.
