# tinyshop

A small shop service: a catalog, stock, orders, coupons, payments, shipping, emails and reports.
Everything lives in memory in `tinyshop.store.Store`, which can be saved to JSON and loaded again.
`tinyshop.app.build_shop()` wires the parts together, and `tinyshop.api.handle()` is the entry point.
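
A minimal standalone sketch of that layout: one in-memory store with a JSON round trip, one function that wires the parts, and one entry point.
It does not import `tinyshop`. `DemoStore`, `DemoOrders`, `build_demo_shop`, `demo_handle`, their fields and methods, the stock check, and the request format are all hypothetical, so the real signatures may differ.

```python
import json
from dataclasses import asdict, dataclass, field


@dataclass
class DemoStore:
    """Hypothetical stand-in for the store; the fields are assumptions."""

    stock: dict = field(default_factory=dict)  # SKU -> units available
    orders: list = field(default_factory=list)  # one dict per placed order

    def to_json(self):
        # All state is plain dicts and lists, so it serializes directly.
        return json.dumps(asdict(self))

    @classmethod
    def from_json(cls, text):
        return cls(**json.loads(text))


class DemoOrders:
    """Hypothetical part that keeps its state in the shared store."""

    def __init__(self, store):
        self.store = store

    def place(self, sku, qty):
        # Assumed check: reject non-positive quantities and overselling.
        if qty <= 0 or self.store.stock.get(sku, 0) < qty:
            return {"ok": False, "error": "cannot fill order"}
        self.store.stock[sku] -= qty
        self.store.orders.append({"sku": sku, "qty": qty})
        return {"ok": True}


def build_demo_shop(store):
    """Hypothetical wiring step: hand the same store to each part."""
    return {"store": store, "orders": DemoOrders(store)}


def demo_handle(shop, request):
    """Hypothetical entry point; the request format is an assumption."""
    if request.get("action") == "order":
        return shop["orders"].place(request["sku"], request["qty"])
    return {"ok": False, "error": "unknown action"}


shop = build_demo_shop(DemoStore(stock={"mug": 3}))
result = demo_handle(shop, {"action": "order", "sku": "mug", "qty": 2})
restored = DemoStore.from_json(shop["store"].to_json())
print(restored.stock)  # {'mug': 1}
```

In this sketch `DemoOrders` holds no state beyond its reference to the store, so passing `restored` to `build_demo_shop` gives back an equivalent shop.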

The rules the code must follow are in `RULES.md`.
