# Rules the code must keep

### Who may do what
1. A customer reads only their own orders. Staff and admins read any order. Nobody else reads any order.
2. Only staff and admins refund, import, or export data about more than one customer.
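
A minimal sketch of rules 1 and 2 as two checks that deny by default. The `User` and `Order` types, their
fields, the role strings and both function names are hypothetical, not taken from the shop's code.

```python
from dataclasses import dataclass
from typing import Optional

STAFF_ROLES = {"staff", "admin"}  # hypothetical role names


@dataclass(frozen=True)
class User:  # hypothetical
    id: str
    role: str


@dataclass(frozen=True)
class Order:  # hypothetical
    id: str
    customer_id: str


def is_staff(user: Optional[User]) -> bool:
    """Rule 2: the gate for actions that only staff and admins may take."""
    return user is not None and user.role in STAFF_ROLES


def may_read_order(user: Optional[User], order: Order) -> bool:
    """Rule 1: staff read any order, a customer reads their own, nobody else reads any."""
    if user is None:
        return False
    if is_staff(user):
        return True
    # An unknown role fails this test even when the ids happen to match.
    return user.role == "customer" and user.id == order.customer_id
```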

### Orders
3. A line's quantity is at least 1 and its unit price is never negative.
4. Merging line items never loses quantity.
5. Each order owns its data. Changing one order never changes another.
6. Every change of an order's status writes exactly one audit entry that names who did it.
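
One way rules 3 to 6 could look in code. `Line`, `Order`, `merge_lines`, `set_status` and the audit entry's
fields are hypothetical. The sketch assumes that lines merge only when both product and unit price match.

```python
from dataclasses import dataclass, field


@dataclass(frozen=True)
class Line:  # hypothetical
    sku: str
    quantity: int
    unit_cents: int

    def __post_init__(self) -> None:
        # Rule 3: an invalid line cannot be built at all.
        if self.quantity < 1:
            raise ValueError("quantity must be at least 1")
        if self.unit_cents < 0:
            raise ValueError("unit price must not be negative")


def merge_lines(lines: list[Line]) -> list[Line]:
    """Rule 4: add quantities up, never overwrite them."""
    totals: dict[tuple[str, int], int] = {}
    for line in lines:
        key = (line.sku, line.unit_cents)  # assumption: merge on product and price
        totals[key] = totals.get(key, 0) + line.quantity
    return [Line(sku, qty, cents) for (sku, cents), qty in totals.items()]


@dataclass
class Order:  # hypothetical
    id: str
    status: str = "open"
    # Rule 5: every order gets a fresh list instead of sharing one default.
    lines: list[Line] = field(default_factory=list)


def set_status(order: Order, status: str, actor: str, audit: list[dict]) -> None:
    """Rule 6: one audit entry per real change, naming who made it."""
    if status == order.status:
        return  # nothing changes, so nothing is written
    audit.append({"order": order.id, "from": order.status, "to": status, "by": actor})
    order.status = status
```

Sending every status change through one function makes "exactly one entry" easy to check.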

### Money
7. Amounts are whole cents. A fraction of a cent rounds half up.
8. Ten or more units earn a bulk discount: 5 percent per full ten units, 25 percent at most.
9. A customer uses a coupon at most once, whatever the letter case. An expired coupon is refused.
10. A price change applies to every line added after it, however the price was changed.
11. Tax is charged once, on the goods after discounts.
12. The refunds on an order never add up to more than was captured for it.
13. A customer earns one loyalty point per full 100 cents captured.
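
A sketch of the arithmetic in rules 7 to 9 and 11 to 13, using integers only. All function names are
hypothetical. It assumes a whole-number tax percentage, a single product per total, and a coupon that
counts as expired from its expiry instant onwards.

```python
from datetime import datetime


def percent_of(cents: int, percent: int) -> int:
    """Rule 7: round half up. Adding 50 before dividing is correct for amounts >= 0."""
    return (cents * percent + 50) // 100


def bulk_percent(units: int) -> int:
    """Rule 8: 5 percent per full ten units, capped at 25."""
    return min(25, 5 * (units // 10))


def total_with_tax(units: int, unit_cents: int, tax_percent: int) -> int:
    """Rule 11: discount first, then tax once on what is left."""
    gross = units * unit_cents
    net = gross - percent_of(gross, bulk_percent(units))
    return net + percent_of(net, tax_percent)


def redeem(used: set[tuple[str, str]], customer: str, code: str,
           expires: datetime, now: datetime) -> None:
    """Rule 9: casefold() makes SAVE10 and save10 the same coupon."""
    key = (customer, code.casefold())
    if now >= expires:  # assumption: the expiry instant itself is too late
        raise ValueError("coupon expired")
    if key in used:
        raise ValueError("coupon already used")
    used.add(key)


def may_refund(captured: int, earlier_refunds: list[int], amount: int) -> bool:
    """Rule 12: compare the running total, not only the new refund."""
    return amount > 0 and sum(earlier_refunds) + amount <= captured


def loyalty_points(captured: int) -> int:
    """Rule 13: only full hundreds count."""
    return captured // 100
```

With 23 units at 199 cents and an assumed 19 percent tax, the goods cost 4577 cents, the 10 percent discount
is 458, tax on the remaining 4119 is 783, and the total is 4902.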

### Stock
14. Stock never goes below zero. Cancelling an order gives back what it had reserved.
15. Work done inside `Store.transaction()` is all or nothing: when it fails, every table is as it was
    before. The metrics counters are the one exception.
16. Saving the store and loading it again gives the same shop. Whatever worked before the save works
    after the load.
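
A minimal sketch of rules 14 and 15 that rolls back by restoring a deep-copied snapshot. The real
`Store.transaction()` may work differently. `SketchStore`, its table names, `reserve` and `cancel` are
hypothetical.

```python
import copy
from contextlib import contextmanager


class SketchStore:  # hypothetical stand-in for Store
    def __init__(self, stock: dict[str, int]) -> None:
        self.tables = {"stock": dict(stock), "reserved": {}}
        self.metrics = {"reserve_calls": 0}  # kept outside the tables, so never rolled back

    @contextmanager
    def transaction(self):
        # A shallow copy would share the inner dicts and keep half-done changes.
        snapshot = copy.deepcopy(self.tables)
        try:
            yield
        except BaseException:
            self.tables = snapshot
            raise

    def reserve(self, order_id: str, items: dict[str, int]) -> None:
        self.metrics["reserve_calls"] += 1
        with self.transaction():
            held = self.tables["reserved"].setdefault(order_id, {})
            for sku, qty in items.items():
                left = self.tables["stock"].get(sku, 0) - qty
                if left < 0:
                    raise ValueError(f"not enough stock for {sku}")
                self.tables["stock"][sku] = left
                held[sku] = held.get(sku, 0) + qty

    def cancel(self, order_id: str) -> None:
        with self.transaction():
            # pop() forgets the reservation, so a second cancel gives back nothing.
            for sku, qty in self.tables["reserved"].pop(order_id, {}).items():
                self.tables["stock"][sku] += qty
```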

### Shipping
17. Shipping a batch never fails on an unknown order id. It reports the id.
18. A parcel of up to and including 500 g is small, one of up to and including 2000 g is medium, and
    anything heavier is large.
19. Goods worth 2500 cents or more ship at half price, and goods worth 5000 cents or more ship free.
20. Insurance costs 2 percent of the goods value before discounts.
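
The shipping rules mostly turn on their boundaries, which this sketch spells out. The function names and
the `base_cents` parameter are hypothetical. It assumes that `ship_batch` ships the orders it does know, and
that fractions of a cent round half up as in rule 7.

```python
def parcel_size(grams: int) -> str:
    """Rule 18: both upper limits are inclusive."""
    if grams <= 500:
        return "small"
    if grams <= 2000:
        return "medium"
    return "large"


def shipping_cents(base_cents: int, goods_cents: int) -> int:
    """Rule 19: test the higher threshold first, or it is never reached."""
    if goods_cents >= 5000:
        return 0
    if goods_cents >= 2500:
        return (base_cents + 1) // 2  # half, with an odd cent rounded up
    return base_cents


def insurance_cents(gross_goods_cents: int) -> int:
    """Rule 20: pass the value before discounts. The result rounds half up."""
    return (gross_goods_cents * 2 + 50) // 100


def ship_batch(statuses: dict[str, str], order_ids: list[str]) -> list[str]:
    """Rule 17: mark known orders as shipped and return the unknown ids."""
    unknown = []
    for order_id in order_ids:
        if order_id in statuses:
            statuses[order_id] = "shipped"
        else:
            unknown.append(order_id)
    return unknown
```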

### Messages
21. A customer who opted out gets no email of any kind.
22. One failing event handler never stops the others. Every handler that is subscribed when an event is
    published gets it exactly once.
23. No digest is sent when nothing is pending.
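
A sketch of rules 21 to 23. `EventBus`, `send_email`, `send_digest` and the `opted_out` field are
hypothetical. It assumes that subscribing the same handler twice counts as one subscription, and a plain
list stands in for real mail delivery.

```python
import logging
from typing import Callable

log = logging.getLogger(__name__)


class EventBus:  # hypothetical
    def __init__(self) -> None:
        self._handlers: list[Callable[[dict], None]] = []

    def subscribe(self, handler: Callable[[dict], None]) -> None:
        if handler not in self._handlers:  # assumption: duplicates are ignored
            self._handlers.append(handler)

    def unsubscribe(self, handler: Callable[[dict], None]) -> None:
        self._handlers.remove(handler)

    def publish(self, event: dict) -> None:
        # Loop over a copy: a handler that unsubscribes must not make the loop skip the next one.
        for handler in list(self._handlers):
            try:
                handler(event)
            except Exception:
                log.exception("event handler failed")  # record it and move on


def send_email(customer: dict, text: str, outbox: list) -> None:
    """Rule 21: the opt-out check sits in the one place every email passes through."""
    if not customer["opted_out"]:
        outbox.append((customer["email"], text))


def send_digest(customer: dict, pending: list[str], outbox: list) -> None:
    """Rule 23: an empty digest is never sent."""
    if pending:
        send_email(customer, "\n".join(pending), outbox)
```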

### Reports and files
24. A status reads as its plain lower-case word (open, paid, shipped, cancelled) wherever a person sees
    it: exports, audit entries and emails.
25. Times are timezone-aware and in UTC everywhere. A time without an offset is bad input.
26. An import never stops on a bad row and never stores part of one. It reports the line number and the
    reason, and carries on. A row with too few or too many fields is a bad row.
27. Paging through a list shows every order exactly once.
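
Rules 24 to 27 can be sketched as below. The CSV format with a header row, its three columns, and the names
`Status`, `parse_utc`, `import_rows` and `page` are all assumptions.

```python
import csv
import io
from datetime import datetime, timezone
from enum import Enum


class Status(Enum):  # rule 24: show Status.PAID.value, since str() gives "Status.PAID"
    OPEN = "open"
    PAID = "paid"
    SHIPPED = "shipped"
    CANCELLED = "cancelled"


def parse_utc(text: str) -> datetime:
    """Rule 25: refuse a time without an offset and convert the rest to UTC."""
    moment = datetime.fromisoformat(text)
    if moment.utcoffset() is None:
        raise ValueError("time has no offset")
    return moment.astimezone(timezone.utc)


def import_rows(text: str) -> tuple[list[dict], list[tuple[int, str]]]:
    """Rule 26: return the good rows and a (line number, reason) pair per bad row."""
    reader = csv.reader(io.StringIO(text, newline=""))
    next(reader, None)  # assumption: the first line is a header
    rows, errors = [], []
    while True:
        try:
            fields = next(reader, None)
            if fields is None:
                return rows, errors
            if len(fields) != 3:  # hypothetical columns: id, status, placed_at
                raise ValueError(f"expected 3 fields, got {len(fields)}")
            # Build the whole row before storing it, so a bad field stores nothing.
            row = {"id": fields[0], "status": Status(fields[1]), "placed_at": parse_utc(fields[2])}
            rows.append(row)
        except (ValueError, OverflowError, csv.Error) as error:
            errors.append((reader.line_num, str(error)))


def page(orders: list[dict], number: int, size: int) -> list[dict]:
    """Rule 27: pages start at 1. The id breaks ties, so the order is the same on every call."""
    ordered = sorted(orders, key=lambda o: (o["placed_at"], o["id"]))
    start = (number - 1) * size
    return ordered[start:start + size]
```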

### API
28. Bad input answers 400, a forbidden action 403, an unknown id 404 and missing stock 409. None of
    these ever answers 500.
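
One way to keep rule 28 is to give each expected failure its own exception type and map them in one place.
The exception names, `parse_body`, `respond` and the `{"error": ...}` body shape are hypothetical.

```python
import json
from typing import Any, Callable


class ApiError(Exception):  # hypothetical base for every expected failure
    status = 400


class BadInput(ApiError):
    status = 400


class Forbidden(ApiError):
    status = 403


class NotFound(ApiError):
    status = 404


class OutOfStock(ApiError):
    status = 409


def parse_body(raw: str) -> dict:
    """Turn malformed JSON into BadInput, so it cannot surface as a 500."""
    try:
        body = json.loads(raw)
    except ValueError as error:  # JSONDecodeError is a ValueError
        raise BadInput("body is not valid JSON") from error
    if not isinstance(body, dict):
        raise BadInput("body must be a JSON object")
    return body


def respond(action: Callable[[], Any]) -> tuple[int, Any]:
    """Run an action and map expected failures. Real bugs still propagate."""
    try:
        return 200, action()
    except ApiError as error:
        return error.status, {"error": str(error)}
```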

### The web page
`python -m tinyshop.web --port 8000` serves one page on 127.0.0.1 with the same demo data every time. The page
calls the API with JSON and names the signed-in person in the `X-User` header.
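
A sketch of what such a call could look like from outside the page. The host, port and `X-User` header come
from the text above. The helper name is this sketch's own.

```python
import json
from typing import Optional
from urllib.request import Request

BASE_URL = "http://127.0.0.1:8000"


def api_request(user: str, path: str, payload: Optional[dict] = None) -> Request:
    """Build (but do not send) a request: a POST with a JSON body, or a GET without one."""
    headers = {"X-User": user, "Accept": "application/json"}
    data = None
    if payload is not None:
        headers["Content-Type"] = "application/json"
        data = json.dumps(payload).encode("utf-8")
    return Request(BASE_URL + path, data=data, headers=headers)
```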

29. Every amount on the page reads as euros with two decimals, and is exactly the amount the API gave.
30. An amount a person types is read to the cent, or refused before anything is sent.
31. A refused action shows why, and leaves the page as it was: the same person, order and page of orders.
32. One click does one thing. A second click while the first is still on its way does nothing.
33. Paging forward and back through a person's orders shows each order exactly once, in the sequence they were placed.
34. The staff panel is shown only to staff and admins. The server checks every action anyway.
35. Every control has a label that a screen reader reads out.
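
Rules 29 and 30 hold when amounts never pass through a float. This sketch shows the logic in Python, and the
page's own script would need the same steps. Both function names, the leading `€` sign and accepting a comma
as the decimal mark are assumptions.

```python
import re

# Whole euros, then optionally a point or comma (assumption) and one or two digits.
AMOUNT = re.compile(r"(\d+)(?:[.,](\d{1,2}))?", re.ASCII)


def format_euros(cents: int) -> str:
    """Rule 29: split with integer division, so the digits match the API's amount."""
    sign = "-" if cents < 0 else ""
    euros, rest = divmod(abs(cents), 100)
    return f"{sign}€{euros}.{rest:02d}"


def parse_euros(text: str) -> int:
    """Rule 30: return exact cents, or refuse the text."""
    match = AMOUNT.fullmatch(text.strip())
    if match is None:
        raise ValueError("enter an amount such as 12.50")
    euros, fraction = match.groups()
    # Pad on the right: "12.5" means 50 cents, not 5.
    return int(euros) * 100 + int((fraction or "").ljust(2, "0"))
```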
