# Runbook: OOMKilled / OutOfMemoryError

**Symptom:** container exits 137, `OOMKilled` in pod events, heap-exhausted
errors in application logs.
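
The pod-side symptoms can be checked mechanically. A minimal sketch, assuming
the input is the parsed output of `kubectl get pod <pod> -o json`; the helper
name `oom_killed_containers` and the sample pod are hypothetical.

```python
# A process killed by a signal exits with 128 + signal number; SIGKILL is 9.
SIGKILL_EXIT_CODE = 128 + 9


def oom_killed_containers(pod):
    """Hypothetical helper: names of containers terminated as OOMKilled."""
    hits = []
    for status in pod.get("status", {}).get("containerStatuses", []):
        # A restarted container keeps the previous termination in lastState.
        for key in ("state", "lastState"):
            terminated = status.get(key, {}).get("terminated")
            if (
                terminated
                and terminated.get("reason") == "OOMKilled"
                and terminated.get("exitCode") == SIGKILL_EXIT_CODE
            ):
                hits.append(status["name"])
                break
    return hits


# Hypothetical, trimmed pod status for illustration only.
sample_pod = {
    "status": {
        "containerStatuses": [
            {
                "name": "checkout-svc",
                "state": {"running": {}},
                "lastState": {
                    "terminated": {"reason": "OOMKilled", "exitCode": 137}
                },
            }
        ]
    }
}

print(oom_killed_containers(sample_pod))  # ['checkout-svc']
```

The check requires both the reason and the exit code, so a container that was
sent SIGKILL for some other reason is not reported.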

**Triage:**

1. Confirm the kill is the kubelet OOM killer (exit 137) and not an
   application-level limit.
2. Open the deployment manifest at `infra/k8s/<service>-deploy.yaml`
   and check `spec.template.spec.containers[].resources.limits.memory`.
3. If the limit is below the service's documented working set (checkout-svc
   needs ~400Mi after the pricing cache warms), raise the limit. 512Mi is
   the standard next tier.
4. Keep `requests.memory` at or below the new limit.
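
Steps 2 to 4 can be sketched as a small check. It assumes the manifest is
already parsed into a dict and that memory quantities are whole numbers with a
`Ki`, `Mi`, or `Gi` suffix (or plain bytes). The helpers `to_bytes` and
`triage_memory` and the 256Mi starting values are hypothetical; 400Mi and 512Mi
come from step 3.

```python
# Assumption: only binary suffixes and integer values are handled.
UNITS = {"Ki": 2**10, "Mi": 2**20, "Gi": 2**30}


def to_bytes(quantity):
    """Hypothetical helper: convert a quantity such as '512Mi' to bytes."""
    for suffix, factor in UNITS.items():
        if quantity.endswith(suffix):
            return int(quantity[: -len(suffix)]) * factor
    return int(quantity)


def triage_memory(manifest, working_set, next_tier="512Mi"):
    """Hypothetical helper: (name, limit, proposed limit, request fits)."""
    if to_bytes(next_tier) < to_bytes(working_set):
        raise ValueError("next tier is still below the working set")
    findings = []
    for container in manifest["spec"]["template"]["spec"]["containers"]:
        resources = container.get("resources", {})
        # Step 2: read the current limit; skip containers that set none.
        limit = resources.get("limits", {}).get("memory")
        if limit is None:
            continue
        # Step 3: raise the limit only if it is below the working set.
        too_low = to_bytes(limit) < to_bytes(working_set)
        proposed = next_tier if too_low else limit
        # Step 4: the request must stay at or below the proposed limit.
        request = resources.get("requests", {}).get("memory")
        fits = request is None or to_bytes(request) <= to_bytes(proposed)
        findings.append((container["name"], limit, proposed, fits))
    return findings


# Hypothetical manifest fragment; the 256Mi values are illustrative.
container = {
    "name": "checkout-svc",
    "resources": {
        "requests": {"memory": "256Mi"},
        "limits": {"memory": "256Mi"},
    },
}
manifest = {"spec": {"template": {"spec": {"containers": [container]}}}}

print(triage_memory(manifest, working_set="400Mi"))
# [('checkout-svc', '256Mi', '512Mi', True)]
```

The sketch applies one working set to every container, so pods with sidecars
would need a per-container value.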

**Fix:** open a PR against the infra repo with the corrected limit. Do not
hot-patch the live deployment.
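
One way to preview the PR change is to edit the manifest text and print a
unified diff. A minimal sketch, assuming block-style YAML with exactly one
`limits` memory entry; the helper `limit_diff`, the sample manifest, its path,
and the 256Mi values are hypothetical.

```python
import difflib
import re

# Matches the memory value under a block-style "limits:" key, skipping any
# sibling "key: value" lines (for example cpu) that precede it.
LIMIT = re.compile(r"(limits:\n(?:[ ]+[\w./-]+: .*\n)*?[ ]+memory: )\S+")


def limit_diff(text, path, new_limit):
    """Hypothetical helper: unified diff that sets the memory limit."""
    updated, count = LIMIT.subn(lambda m: m.group(1) + new_limit, text)
    if count != 1:
        raise ValueError(f"expected one memory limit, found {count}")
    return "".join(
        difflib.unified_diff(
            text.splitlines(keepends=True),
            updated.splitlines(keepends=True),
            fromfile=f"a/{path}",
            tofile=f"b/{path}",
        )
    )


# Hypothetical manifest fragment and path, for illustration only.
sample = """\
spec:
  template:
    spec:
      containers:
        - name: checkout-svc
          resources:
            requests:
              memory: 256Mi
            limits:
              memory: 256Mi
"""
diff = limit_diff(sample, "infra/k8s/checkout-svc-deploy.yaml", "512Mi")
print(diff)
```

Editing the text rather than re-serializing the YAML leaves comments and key
order intact, so the diff touches only the limit line.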
